## Description
<!-- Describe what you changed and why -->

## Quickstart
<!-- Check each quickstart affected by your changes -->
- [ ] Computer Use Demo
- [ ] Customer Support Agent
- [ ] Financial Data Analyst
- [ ] N/A

## Type of Change
- [ ] Bug fix
- [ ] New feature
- [ ] Documentation update
- [ ] Code refactoring
- [ ] Other (please describe):

## Testing
<!-- Describe the testing you've done -->
- [ ] Added/updated unit tests
- [ ] Tested manually
- [ ] Verified in a development environment

## Screenshots
<!-- If applicable, add screenshots to help explain your changes -->

## Additional Notes
<!-- Add any other context or notes about your changes -->